# Reg Monitor — managed-agent template

## Overview

Checks regulatory feeds on a schedule, filters items by the deploying team's materiality threshold, runs a quick gap check against the policy library for always-material items, and writes a digest. It shares its source with the [`reg-change-monitor`](../../regulatory-legal/agents/reg-change-monitor.md) Claude Code agent and the [`reg-feed-watcher`](../../regulatory-legal/skills/reg-feed-watcher) / [`policy-diff`](../../regulatory-legal/skills/policy-diff) skills; this directory is the Managed Agent cookbook for `POST /v1/agents`.
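
A minimal sketch of the branch in that flow: only always-material items go through the gap check. The function name, the tab-separated input, and the short tier and action labels are hypothetical, and sending unrecognized tiers to a human is an assumption, not documented agent behavior.

```bash
# Hypothetical helper: reads "tier<TAB>title" lines on stdin,
# prints "action<TAB>title" lines. All labels are assumed.
route_items() {
  tab=$(printf '\t')
  while IFS="$tab" read -r tier title; do
    case "$tier" in
      always)     action='gap-check' ;;    # compare to policy library, then digest
      review|fyi) action='digest-only' ;;  # listed without a gap check
      *)          action='needs-human' ;;  # assumption: never drop an unknown tier
    esac
    printf '%s\t%s\n' "$action" "$title"
  done
}

# Placeholder items, not real feed data.
printf 'always\tFinal rule A\nfyi\tAgency speech B\n' | route_items
```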

## ⚠️ Before you deploy

- **Digest items are screened leads, not legal conclusions.** The materiality filter applies a configurable threshold, not legal judgment. A regulatory change the agent classifies as "informational" may still be material to your business. A change it flags as "material" may turn out not to apply. Review every digest; a licensed attorney decides whether an item requires action, disclosure, policy change, or escalation.
- **The policy gap check is a first pass, not a legal assessment of applicability.** It compares new regulatory text against your policy library using heuristics. A "gap" is a lead for a lawyer to evaluate; an "aligned" result does not certify compliance.
- **The materiality threshold is your calibration, not law.** If your `## Materiality threshold` section is stale or was tuned for a different risk posture, the triage inherits that error. Recheck it before enabling scheduled runs.
- **The watchlist is a coverage assertion you made.** A regulator not on the watchlist may still publish something material. Missing a regulator is a configuration bug, not a feed bug.
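
One way to test the coverage assertion is to compare the watchlist against an independently maintained list of regulators you answer to. This sketch assumes the configuration is a markdown file whose `## Regulators we watch` table has the regulator name in its first column; `missing_regulators` and the expected-list file are hypothetical.

```bash
# Hypothetical helper: prints each name in $2 (one per line) that is absent
# from the first column of the watchlist table in config file $1.
missing_regulators() {
  # Assumption: markdown table, regulator name in the first column.
  watched=$(awk -F'|' '
    /^## / { in_section = ($0 == "## Regulators we watch"); next }
    in_section && /^\|/ { name = $2; gsub(/^[ \t]+|[ \t]+$/, "", name); print name }
  ' "$1")
  while IFS= read -r name; do
    [ -n "$name" ] || continue
    # Exact, whole-line match against the watched names.
    printf '%s\n' "$watched" | grep -Fxq -- "$name" || printf '%s\n' "$name"
  done < "$2"
}

# Placeholder config and expected list.
cfg=$(mktemp); expected=$(mktemp)
printf '## Regulators we watch\n| Regulator | Scope |\n|---|---|\n| SEC | US |\n' > "$cfg"
printf 'SEC\nCFPB\n' > "$expected"
missing_regulators "$cfg" "$expected"   # prints: CFPB
rm -f "$cfg" "$expected"
```

The check is only as complete as the expected list, so it catches drift between two lists you own, not regulators nobody has identified.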

## Deploy

```bash
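# Run from this directory; the script path below is relative to it.
export ANTHROPIC_API_KEY=sk-ant-...
export GDRIVE_MCP_URL=...   # gdrive connector (orchestrator only)
../../scripts/deploy-managed-agent.sh reg-monitor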
```
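
A small pre-deploy check can catch an unset variable or a missing configuration section early. This is a sketch, assuming your regulatory-legal configuration is a local markdown file with the headings written exactly as named in this README; `preflight` and the config path are hypothetical and not part of the deploy script.

```bash
# Hypothetical helper: reports every missing item; returns 1 if any is missing.
preflight() {
  cfg=$1
  rc=0
  [ -n "${ANTHROPIC_API_KEY:-}" ] || { echo 'missing env: ANTHROPIC_API_KEY'; rc=1; }
  [ -n "${GDRIVE_MCP_URL:-}" ]    || { echo 'missing env: GDRIVE_MCP_URL'; rc=1; }
  # Assumption: each heading appears verbatim on its own line.
  for heading in '## Materiality threshold' '## Regulators we watch'; do
    grep -Fxq -- "$heading" "$cfg" || { echo "missing section: $heading"; rc=1; }
  done
  return "$rc"
}

# Usage (config path is a placeholder):
# preflight ./my-config.md && ../../scripts/deploy-managed-agent.sh reg-monitor
```

It confirms that the sections exist, not that their contents are current.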

## Steering events

See [`steering-examples.json`](./steering-examples.json). The default weekly sweep uses the first example. The other two cover a targeted deep check on a specific development and a gap analysis on a flagged item.

## Security & handoffs

Regulatory feed content (Federal Register entries, agency RSS posts, paid feed alerts) is **untrusted input**. The agent isolates it across three tiers, so the only tier that reads it cannot write files:

| Tier | Touches untrusted docs? | Tools | Connectors |
|---|---|---|---|
| **`feed-reader`** | **Yes** | `Read`, `Grep`, `WebFetch` only | None |
| `materiality-filter` / Orchestrator | No | `Read`, `Grep`, `Glob`, `Agent` | gdrive (orchestrator only) |
| **`digest-writer`** (Write-holder) | No | `Read`, `Write`, `Edit` | None |

`feed-reader` returns length-capped, schema-validated JSON. `materiality-filter` is pure computation over that JSON plus the regulatory-legal configuration on disk, with no MCP or web access. `digest-writer` produces `./out/reg-digest-<YYYY-MM-DD>.md` and emits a `handoff_request` for Slack delivery.

**Handoffs:** the orchestrator routes the `handoff_request` from `digest-writer` to a Slack send worker using the channel from the deploying team's House style configuration. The agent never sends Slack messages itself.

**Not guaranteed:** this agent surfaces changes and flags potential policy gaps; a lawyer decides whether a regulatory change requires action and who owns the response.

## Adaptation notes

Before you trust the output on your workflow:

- **Point `feed-reader` at your sources.** The default target is the Federal Register (free public API, no MCP needed). If your firm subscribes to a paid regulatory feed or uses direct agency RSS, add the endpoints to the `feed-reader` `web_fetch` allowlist and adjust the orchestrator's scan plan. If you have only free sources, the Federal Register API alone is workable.
- **Configure the digest delivery channel.** `digest-writer` emits a `handoff_request` that names a Slack channel. The orchestrator reads that channel from your regulatory-legal configuration's **House style → Reg digest** field. Set it before the first scheduled run, or the handoff will dead-letter instead of being delivered. Teams that want the digest by email or on a Confluence page instead should swap the handoff target in the orchestrator allowlist.
- **Tune the materiality threshold.** `materiality-filter` reads your configuration's `## Materiality threshold` section, which defines three tiers: always material, review-worthy, and FYI. Confirm the tiers reflect your current risk posture before enabling scheduled runs. A threshold set too low floods the digest; one set too high misses obligations with deadlines.
- **Update the watchlist.** `materiality-filter` also reads the `## Regulators we watch` table. Add or remove regulators as your regulatory footprint changes.
- **Confirm the work-product header.** The headless append in `agent.yaml` instructs the agent to prepend your configuration's work-product header. Verify the header language with your general counsel before turning this on.
- **Set the cadence.** Weekly is the default. Active regulatory environments (financial services rulemaking cycles, cross-border AI regulation) may warrant daily runs. The cadence lives in your own workflow engine; the cookbook does not schedule itself.
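
To spot-check the default source by hand, you can query the Federal Register for one agency over the window since your last run. This is a sketch: `fr_url` is hypothetical, the endpoint and parameter names are not taken from this cookbook and should be verified against the Federal Register API documentation, and `feed-reader` may build its queries differently.

```bash
# Hypothetical helper: $1 = agency slug, $2 = earliest publication date (YYYY-MM-DD).
# Assumption: endpoint and parameter names match the public Federal Register API.
fr_url() {
  base='https://www.federalregister.gov/api/v1/documents.json'
  # %5B and %5D are the percent-encoded [ and ] in conditions[...].
  agency="conditions%5Bagencies%5D%5B%5D=$1"
  since="conditions%5Bpublication_date%5D%5Bgte%5D=$2"
  printf '%s\n' "$base?$agency&$since&order=newest&per_page=100"
}

# Example agency slug and date; prints the URL without fetching it.
fr_url securities-and-exchange-commission 2024-01-01

# To fetch (needs network access):
# curl -fsS "$(fr_url securities-and-exchange-commission 2024-01-01)"
```

Passing the date of the last successful run, rather than a fixed seven-day offset, keeps a skipped run or a change of cadence from leaving a gap in coverage.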
